---
title: Claude Opus 4.6
url: https://platform.claude.com/docs/en/models/opus-4-6/overview
description: "Claude Opus 4.6 reference: lifecycle status, model IDs on every platform, context window, output limits, pricing, and migration resources. Claude Opus 4.6 is a legacy model; Claude Opus 5.6 is the current Opus model."
---

**Legacy.** Released February 5, 2026.

Claude Opus 4.6 is still available, but consider migrating to Claude Opus 5.6, the current Opus model. [See Claude Opus 5.6](https://platform.claude.com/docs/en/models/opus-5-6/overview) · [Migrate to Claude Opus 5.6](https://platform.claude.com/docs/en/models/opus-5-6/migration-guide#migrating-from-claude-opus-46)

Model ID: `claude-opus-4-6`

Context window: 1M tokens · Max output: 128K tokens · Input pricing: $5 / MTok · Output pricing: $25 / MTok

[Announcement](https://www.anthropic.com/news/claude-opus-4-6)

## How it compares to the current lineup

| Model | Context | Max output | Price / MTok | Thinking | Default effort | Knowledge cutoff |
| :---- | :---- | :---- | :---- | :---- | :---- | :---- |
| [Claude Fable 5.2](https://platform.claude.com/docs/en/models/fable-5-2/overview) | 1M | 128K | $8 / $40 | Adaptive (always on) | `high` | Jun 2026 |
| [Claude Opus 5.6](https://platform.claude.com/docs/en/models/opus-5-6/overview) | 1M | 128K | $4 / $20 | Adaptive (always on) | `medium` | Oct 2026 |
| **Claude Opus 4.6** (this model) | 1M | 128K | $5 / $25 | Adaptive (extended deprecated) | `high` | May 2025 |
| [Claude Sonnet 5.6](https://platform.claude.com/docs/en/models/sonnet-5-6/overview) | 1M | 128K | $2 / $10 | Adaptive (always on) | `medium` | Oct 2026 |
| [Claude Haiku 5.5](https://platform.claude.com/docs/en/models/haiku-5-5/overview) | 1M | 128K | From $0.10 / $0.50 | Adaptive | `medium` | Jun 2026 |

* **Context:** On the current tokenizer (introduced with Claude Opus 4.7), 1M tokens is roughly 555K words or 2.5M Unicode characters. Earlier models, including Claude Opus 4.6, fit about 750K words in 1M tokens, or about 150K words in 200K tokens.
* **Max output:** The limit on the synchronous Messages API. On the Message Batches API, Claude Opus 5.5, Claude Opus 5, Claude Sonnet 5.5, Claude Sonnet 5, Claude Haiku 5.5, Claude Opus 4.8, Claude Opus 4.7, Claude Opus 4.6, and Claude Sonnet 4.6 support up to 300K output tokens with the `output-300k-2026-03-24` beta header.
* **Price / MTok:** Base input / output price per million tokens. Batch API requests are 50% off. Prompt cache reads cost 10% of the base input price (2.5% on Claude Fable 5.2, Claude Mythos 5.2, Claude Fable 5.1, and Claude Mythos 5.1; 5% on Claude Opus 5.6, Claude Opus 5.5, Claude Sonnet 5.6, and Claude Sonnet 5.5). See [Pricing](https://platform.claude.com/docs/en/about-claude/pricing) for the full list.
* **Thinking:** Adaptive thinking lets the model decide how much to think, steered by `effort`. Extended thinking is the manual `budget_tokens` mode on earlier models.
* **Default effort:** The default value of the `effort` parameter on the Claude API. Models without a listed value don’t support the parameter.
* **Knowledge cutoff:** The reliable knowledge cutoff, meaning the date through which the model’s knowledge is most extensive and reliable.
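
Because the tokenizer changed after Claude Opus 4.6, the same text maps to a different token count on newer models, so per-token prices don't compare directly. Here is a minimal sketch of that arithmetic using the approximate word ratios and input prices above. It assumes Claude Opus 5.6 uses the current tokenizer, and the names `PROFILES`, `estimate_tokens`, and `estimate_input_cost` are hypothetical.

```python
MTOK = 1_000_000

# Hypothetical lookup: (approximate words per 1M tokens, input USD per MTok).
# Assumption: Claude Opus 5.6 uses the current tokenizer (about 555K words).
PROFILES = {
    "Claude Opus 4.6": (750_000, 5.0),
    "Claude Opus 5.6": (555_000, 4.0),
}


def estimate_tokens(words: int, model: str) -> int:
    """Estimate the token count for a word count, rounded up."""
    words_per_mtok, _ = PROFILES[model]
    # Ceiling division using integers only.
    return -(-words * MTOK // words_per_mtok)


def estimate_input_cost(words: int, model: str) -> float:
    """Estimate the uncached input cost in USD at the base price."""
    _, usd_per_mtok = PROFILES[model]
    return estimate_tokens(words, model) * usd_per_mtok / MTOK


for name in PROFILES:
    tokens = estimate_tokens(300_000, name)
    cost = estimate_input_cost(300_000, name)
    print(f"{name}: ~{tokens:,} tokens, ~${cost:.2f}")
# Claude Opus 4.6: ~400,000 tokens, ~$2.00
# Claude Opus 5.6: ~540,541 tokens, ~$2.16
```

The word ratios are rough averages, so measure token counts on your own content before budgeting.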

## Specifications

### Model IDs

| Platform | Model ID |
| :---- | :---- |
| Claude API | `claude-opus-4-6` |
| [Amazon Bedrock (bedrock-runtime)](https://platform.claude.com/docs/en/build-with-claude/claude-on-amazon-bedrock-legacy) | `global.anthropic.claude-opus-4-6-v1` |
| [Claude Models on Google Cloud (Google managed)](https://platform.claude.com/docs/en/build-with-claude/claude-models-on-google-cloud/google-managed) | `claude-opus-4-6` |
| [Microsoft Foundry](https://platform.claude.com/docs/en/build-with-claude/claude-in-microsoft-foundry) | `claude-opus-4-6` |
| [Claude Platform on AWS](https://platform.claude.com/docs/en/build-with-claude/claude-platform-on-aws) | `claude-opus-4-6` |
| [Claude Models on Google Cloud (Anthropic managed)](https://platform.claude.com/docs/en/build-with-claude/claude-models-on-google-cloud/anthropic-managed) | `claude-opus-4-6` |
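
Only Amazon Bedrock uses a different ID, which matters if one codebase targets several platforms. The following is a minimal sketch of resolving the ID from configuration. The IDs come from the table, while the platform keys and the `model_id_for` helper are hypothetical names for illustration.

```python
# Platform keys are hypothetical labels, not identifiers defined by any SDK.
MODEL_IDS = {
    "claude-api": "claude-opus-4-6",
    "bedrock-runtime": "global.anthropic.claude-opus-4-6-v1",
    "google-cloud-google-managed": "claude-opus-4-6",
    "microsoft-foundry": "claude-opus-4-6",
    "claude-platform-on-aws": "claude-opus-4-6",
    "google-cloud-anthropic-managed": "claude-opus-4-6",
}


def model_id_for(platform: str) -> str:
    """Return the Claude Opus 4.6 model ID for a platform key."""
    try:
        return MODEL_IDS[platform]
    except KeyError:
        # Fail on unknown keys instead of silently falling back to a default.
        known = ", ".join(sorted(MODEL_IDS))
        raise ValueError(f"unknown platform {platform!r}; expected one of: {known}") from None


print(model_id_for("bedrock-runtime"))  # global.anthropic.claude-opus-4-6-v1
```

Keeping the IDs in one table also gives you a single place to edit when you migrate.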

### Pricing

| Feature | Value |
| :---- | :---- |
| Input | $5 / MTok |
| Output | $25 / MTok |
| [5m cache write](https://platform.claude.com/docs/en/build-with-claude/prompt-caching) | $6.25 / MTok |
| [1h cache write](https://platform.claude.com/docs/en/build-with-claude/prompt-caching) | $10 / MTok |
| [Cache read](https://platform.claude.com/docs/en/build-with-claude/prompt-caching) | $0.50 / MTok |
| [Batch API](https://platform.claude.com/docs/en/build-with-claude/batch-processing) | 50% discount on input and output |

[Full price list](https://platform.claude.com/docs/en/about-claude/pricing)
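
To see how these rates combine for one request, here is a minimal cost sketch. The rates come from the table, and the category names and the `estimate_cost` helper are hypothetical.

```python
from decimal import Decimal

MTOK = Decimal(1_000_000)

# USD per million tokens for Claude Opus 4.6 (category names are hypothetical).
RATES = {
    "input": Decimal("5"),
    "output": Decimal("25"),
    "cache_write_5m": Decimal("6.25"),
    "cache_write_1h": Decimal("10"),
    "cache_read": Decimal("0.50"),
}


def estimate_cost(usage: dict[str, int]) -> Decimal:
    """Sum the USD cost of token counts keyed by category."""
    total = Decimal(0)
    for category, tokens in usage.items():
        rate = RATES[category]
        total += rate * tokens / MTOK
    return total


# 20K uncached input tokens, 100K cache-read tokens, and 2K output tokens.
example = estimate_cost({"input": 20_000, "cache_read": 100_000, "output": 2_000})
print(f"${example:.2f}")  # $0.20
```

`Decimal` avoids the binary floating-point rounding that can accumulate when you sum many small charges.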

### Capabilities

| Feature | Value |
| :---- | :---- |
| [Context window](https://platform.claude.com/docs/en/build-with-claude/context-windows) | 1M tokens |
| Max output | 128K tokens |
| [Max output (Batch API, beta)](https://platform.claude.com/docs/en/build-with-claude/batch-processing#extended-output-beta) | 300K tokens |
| [Thinking](https://platform.claude.com/docs/en/build-with-claude/thinking) | Adaptive (extended deprecated) |
| [Default effort](https://platform.claude.com/docs/en/build-with-claude/effort) | `high` |
| Input → output | Text and images → text |
| Reliable knowledge cutoff | May 2025 |
| Training data cutoff | Aug 2025 |
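
The output limits, thinking mode, and effort setting in the table can be sketched as request parameters. This sketch only builds dictionaries and sends nothing. It assumes 128K and 300K mean 128,000 and 300,000 tokens. The field names (`thinking`, `output_config`, and the `anthropic-beta` header) are assumptions to verify against the API reference, and `build_request` is a hypothetical helper.

```python
MODEL_ID = "claude-opus-4-6"
# Assumption: "128K" and "300K" are decimal thousands.
SYNC_MAX_OUTPUT = 128_000
BATCH_BETA_MAX_OUTPUT = 300_000
EXTENDED_OUTPUT_BETA = "output-300k-2026-03-24"


def build_request(
    prompt: str, max_tokens: int, *, effort: str = "high", batch: bool = False
) -> tuple[dict, dict]:
    """Hypothetical helper: return (extra headers, message parameters)."""
    limit = BATCH_BETA_MAX_OUTPUT if batch else SYNC_MAX_OUTPUT
    if not 1 <= max_tokens <= limit:
        raise ValueError(f"max_tokens must be between 1 and {limit}")

    headers = {}
    if max_tokens > SYNC_MAX_OUTPUT:
        # Only reachable for batch requests. The header name is an assumption.
        headers["anthropic-beta"] = EXTENDED_OUTPUT_BETA

    params = {
        "model": MODEL_ID,
        "max_tokens": max_tokens,
        # Assumed field shapes for adaptive thinking and effort.
        "thinking": {"type": "adaptive"},
        "output_config": {"effort": effort},
        "messages": [{"role": "user", "content": prompt}],
    }
    return headers, params


headers, params = build_request("Draft a long report.", 200_000, batch=True)
print(headers)  # {'anthropic-beta': 'output-300k-2026-03-24'}
```

The sketch uses adaptive thinking rather than `budget_tokens` because extended thinking is deprecated on this model.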

### Availability

| Feature | Value |
| :---- | :---- |
| [Status](https://platform.claude.com/docs/en/about-claude/model-deprecations) | Active (legacy) |
| Released | February 5, 2026 |
| Retirement | Not sooner than February 5, 2027 |
| Platforms | Claude API, [Amazon Bedrock (bedrock-runtime)](https://platform.claude.com/docs/en/build-with-claude/claude-on-amazon-bedrock-legacy), [Claude Models on Google Cloud (Google managed)](https://platform.claude.com/docs/en/build-with-claude/claude-models-on-google-cloud/google-managed), [Microsoft Foundry](https://platform.claude.com/docs/en/build-with-claude/claude-in-microsoft-foundry), [Claude Platform on AWS](https://platform.claude.com/docs/en/build-with-claude/claude-platform-on-aws), [Claude Models on Google Cloud (Anthropic managed)](https://platform.claude.com/docs/en/build-with-claude/claude-models-on-google-cloud/anthropic-managed) |
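
The retirement date is a lower bound, not a scheduled shutdown. If you want a reminder as it approaches, a check along these lines could run in CI. It is a minimal sketch: the 90-day threshold and both helper names are hypothetical, and the model deprecations page remains the place to confirm the actual date.

```python
from datetime import date

# Earliest possible retirement date. The actual date may be later.
EARLIEST_RETIREMENT = date(2027, 2, 5)


def days_until_earliest_retirement(today: date) -> int:
    """Days left before retirement becomes possible, never negative."""
    return max((EARLIEST_RETIREMENT - today).days, 0)


def should_plan_migration(today: date, lead_days: int = 90) -> bool:
    """True once the remaining window is within a hypothetical lead time."""
    return days_until_earliest_retirement(today) <= lead_days


print(days_until_earliest_retirement(date(2027, 1, 6)))  # 30
```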

## Resources

<CardGroup cols={3}>
  <Card title="Migrate to Claude Opus 5.6" icon="arrows-left-right" href="https://platform.claude.com/docs/en/models/opus-5-6/migration-guide#migrating-from-claude-opus-46">
    What changes when moving from Claude Opus 4.6 to Claude Opus 5.6.
  </Card>

  <Card title="Claude Opus 5.6" icon="arrow-right" href="https://platform.claude.com/docs/en/models/opus-5-6/overview">
    The current Opus model: overview, specs, and resources.
  </Card>
</CardGroup>

## Reference

<CardGroup cols={3}>
  <Card title="System prompt" icon="text" href="https://platform.claude.com/docs/en/release-notes/system-prompts/overview#claude-opus-4-6">
    The system prompt Claude Opus 4.6 uses on claude.ai and the Claude apps.
  </Card>

  <Card title="System card" icon="file" href="https://www.anthropic.com/claude-opus-4-6-system-card">
    Safety evaluations and deployment decisions for Claude Opus 4.6.
  </Card>

  <Card title="Pricing" icon="coins" href="https://platform.claude.com/docs/en/about-claude/pricing">
    Full price list, including batch discounts and prompt caching rates.
  </Card>

  <Card title="Model IDs and versioning" icon="fingerprint" href="https://platform.claude.com/docs/en/about-claude/models/model-ids-and-versions">
    How model IDs, aliases, and pinned snapshots work.
  </Card>

  <Card title="Model deprecations" icon="clock" href="https://platform.claude.com/docs/en/about-claude/model-deprecations">
    Lifecycle status and retirement commitments for every Claude model.
  </Card>

  <Card title="Amazon Bedrock (bedrock-runtime)" icon="cloud" href="https://platform.claude.com/docs/en/build-with-claude/claude-on-amazon-bedrock-legacy">
    Claude Opus 4.6 is available through the `bedrock-runtime` endpoint (the InvokeModel and Converse APIs) and uses Bedrock-style model IDs.
  </Card>
</CardGroup>